# MCP tunnels
Source: https://claude.com/docs/connectors/mcp-tunnels/overview

MCP tunnels connect Claude to Model Context Protocol (MCP) servers inside your private network.

The MCP tunnels documentation has moved to [MCP tunnels in the Claude Platform docs](https://platform.claude.com/docs/en/agents-and-tools/mcp-tunnels/overview).